---
title: Claude Academy enrollment fields and rules
url: https://platform.claude.com/docs/en/manage-claude/academy-enrollments/fields-and-rules
description: What each field of an enrollment holds, which enrollments the Admin API lists, what a request can set, and how to fix errors.
---

This page lists the fields, rules, and errors that apply when you [read Claude Academy enrollments with the Admin API](https://platform.claude.com/docs/en/manage-claude/academy-enrollments).

## Enrollment fields

This example shows an enrollment in a course that the member hasn’t completed:

```json Enrollment
{
  "type": "academy_enrollment",
  "id": "acen_01JABCDEFGHXYZ",
  "actor": {
    "type": "user_actor",
    "user_id": "user_01J3K4L5M6N7P8",
    "email_address": "sam@example.com"
  },
  "course_id": "acco_tk9do23ky8ac",
  "course_title": "Claude Code 101",
  "status": {
    "type": "in_progress"
  },
  "created_at": "2026-10-03T16:20:00Z",
  "updated_at": "2026-10-04T09:12:30.500000Z",
  "badge_issued_at": null
}
```

An enrollment has these fields. Times are in UTC.

| Field | Description |
| ----- | ----- |
| `type` | `academy_enrollment` |
| `id` | The enrollment’s ID. A member has at most one enrollment in each course. |
| `actor.type` | `user_actor`, for a member. Anthropic can add types. |
| `actor.user_id` | For `user_actor` only: the member’s user ID, which [List members](https://platform.claude.com/docs/en/manage-claude/user-management#list-members) also returns |
| `actor.email_address` | For `user_actor` only: the member’s verified email address, or `null` if they have none |
| `course_id` | The course’s ID |
| `course_title` | The course’s title in English, or `null` if the course isn’t offered to your organization |
| `status.type` | How far the member got. See [Enrollment statuses](https://platform.claude.com/docs/en/manage-claude/academy-enrollments/fields-and-rules#statuses). |
| `status.completed_at` | When the member completed the course, or `null` if the date isn’t known. Only a `completed` status has this field. |
| `created_at` | When the member first enrolled. An enrollment that came from Skilljar, the former course site, has the date from there. |
| `updated_at` | When Claude Academy recorded the enrollment, when its status or badge last changed, or when the member [moved it to your organization](https://platform.claude.com/docs/en/manage-claude/academy-enrollments/fields-and-rules#listed-enrollments), whichever is latest |
| `badge_issued_at` | When the member got the course’s badge, or `null` if they don’t have it |

Enrollments don’t include scores, quiz attempts, time spent, or progress through a course’s lessons. Don’t use `updated_at` (C# and Go: `UpdatedAt`; Java: `updatedAt()`; PHP: `updatedAt`) to measure activity: working through lessons doesn’t change it unless the enrollment’s status or badge also changes.
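Several fields are nullable or present only for some types, so code that reads an enrollment shouldn’t assume they’re set. This is a minimal sketch of reading one, using the JSON example on this page as input. The `Enrollment` class and the `parse_time` and `parse_enrollment` helpers are hypothetical names, not part of an SDK.

```python
from dataclasses import dataclass
from datetime import datetime
from typing import Optional


def parse_time(value: Optional[str]) -> Optional[datetime]:
    """Hypothetical helper: convert a UTC timestamp, passing null through."""
    if value is None:
        return None
    # Before Python 3.11, fromisoformat doesn't accept a trailing "Z".
    return datetime.fromisoformat(value.replace("Z", "+00:00"))


@dataclass(frozen=True)
class Enrollment:
    """Hypothetical container for a subset of the documented fields."""

    id: str
    user_id: Optional[str]
    email_address: Optional[str]
    course_id: str
    course_title: Optional[str]
    status: str
    completed_at: Optional[datetime]
    updated_at: datetime
    badge_issued_at: Optional[datetime]


def parse_enrollment(raw: dict) -> Enrollment:
    """Hypothetical helper: read one enrollment object."""
    actor = raw["actor"]
    # Only user_actor has user_id and email_address; other types can be added.
    is_member = actor["type"] == "user_actor"
    return Enrollment(
        id=raw["id"],
        user_id=actor["user_id"] if is_member else None,
        email_address=actor["email_address"] if is_member else None,
        course_id=raw["course_id"],
        course_title=raw["course_title"],
        status=raw["status"]["type"],
        # Absent unless the status is completed, and can be null even then.
        completed_at=parse_time(raw["status"].get("completed_at")),
        updated_at=parse_time(raw["updated_at"]),
        badge_issued_at=parse_time(raw["badge_issued_at"]),
    )


sample = {
    "type": "academy_enrollment",
    "id": "acen_01JABCDEFGHXYZ",
    "actor": {
        "type": "user_actor",
        "user_id": "user_01J3K4L5M6N7P8",
        "email_address": "sam@example.com",
    },
    "course_id": "acco_tk9do23ky8ac",
    "course_title": "Claude Code 101",
    "status": {"type": "in_progress"},
    "created_at": "2026-10-03T16:20:00Z",
    "updated_at": "2026-10-04T09:12:30.500000Z",
    "badge_issued_at": None,
}

enrollment = parse_enrollment(sample)
print(enrollment.status, enrollment.completed_at)  # in_progress None
```

A `completed_at` of `None` doesn’t mean that the course is unfinished, because a completed enrollment can have an unknown date. Check `status` instead.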

## Enrollment statuses

An enrollment has one of these statuses. Anthropic can add others, so treat any status that your code doesn’t recognize as not completed:

| `status.type` | The member |
| ----- | ----- |
| `enrolled` | Enrolled, and hasn’t started a lesson or taken a quiz on Claude Academy |
| `in_progress` | Started a lesson or took a quiz |
| `completed` | Completed the course. This status is final. |
| `withdrawn` | Withdrew from the course |
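One way to follow that rule is to test for `completed` directly instead of listing the statuses that aren’t complete. In this sketch, `is_completed` is a hypothetical helper, and `some_future_status` is a made-up value that stands in for a status that Anthropic might add.

```python
def is_completed(enrollment: dict) -> bool:
    """Hypothetical helper: True only for the documented completed status."""
    # Any other value, including one this code has never seen, is not completed.
    return enrollment["status"]["type"] == "completed"


# Trimmed-down enrollments; "some_future_status" is a made-up value.
enrollments = [
    {"status": {"type": "completed", "completed_at": None}},
    {"status": {"type": "withdrawn"}},
    {"status": {"type": "some_future_status"}},
]

results = [is_completed(e) for e in enrollments]
print(results)  # [True, False, False]
```

A check such as `status not in ("enrolled", "in_progress", "withdrawn")` would instead count a new status as completed.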

## Request parameters

`GET /v1/organizations/academy/enrollments` takes these parameters. All are optional.

| Parameter | Description |
| ----- | ----- |
| `order_by` | `created_at` (the default) or `updated_at` |
| `order` | `desc` (the default) or `asc` |
| `limit` | How many enrollments a page holds, from 1 to 1,000. The default is 20. |
| `page` | The `next_page` value from the previous response. Send it with the same filters and order. On the last page, `next_page` is `null`. |
| `updated_at[gte]`, `updated_at[gt]` | The start of the time range, inclusive (`gte`) or exclusive (`gt`). The results can also include enrollments that last changed slightly before this time. |
| `updated_at[lte]`, `updated_at[lt]` | The end of the time range, inclusive (`lte`) or exclusive (`lt`) |
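This is a minimal sketch of paging through every enrollment with `page` and `next_page`. It assumes that each response holds its enrollments in a `data` list, which this page doesn’t specify. `fetch` is a hypothetical stand-in for your authenticated request, and the IDs and page token are made up.

```python
from typing import Callable, Iterator


def list_enrollments(fetch: Callable[[dict], dict], params: dict) -> Iterator[dict]:
    """Hypothetical helper: yield enrollments from every page."""
    query = dict(params)
    while True:
        response = fetch(query)
        yield from response["data"]  # Assumption: items are under "data".
        if response["next_page"] is None:
            return  # null marks the last page.
        # Resend the same filters and order, adding only the page token.
        query = {**params, "page": response["next_page"]}


# Made-up responses, keyed by page token (None is the first request).
PAGES = {
    None: {"data": [{"id": "acen_a"}, {"id": "acen_b"}], "next_page": "token_2"},
    "token_2": {"data": [{"id": "acen_c"}], "next_page": None},
}
sent = []


def fake_fetch(query: dict) -> dict:
    """Stand-in for GET /v1/organizations/academy/enrollments."""
    sent.append(query)
    return PAGES[query.get("page")]


ids = [e["id"] for e in list_enrollments(fake_fetch, {"order": "asc", "limit": 2})]
print(ids)  # ['acen_a', 'acen_b', 'acen_c']
```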

The `updated_at` filters require `order_by=updated_at` and a time that includes a time zone, such as `2026-10-08T18:04:10Z`.
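This sketch builds a request for enrollments that changed since a given time, then stores results by `id`, because the lower bound can return an enrollment that you already have. `changes_path`, `upsert`, and the sample ID are hypothetical.

```python
from datetime import datetime, timezone
from urllib.parse import urlencode

PATH = "/v1/organizations/academy/enrollments"


def changes_path(since: datetime) -> str:
    """Hypothetical helper: path for enrollments updated since a time."""
    if since.utcoffset() is None:
        raise ValueError("updated_at filters need a time with a time zone")
    timestamp = since.astimezone(timezone.utc).isoformat().replace("+00:00", "Z")
    query = {
        "order_by": "updated_at",  # Required by the updated_at filters.
        "order": "asc",
        "updated_at[gte]": timestamp,
    }
    return f"{PATH}?{urlencode(query, safe='[]')}"


def upsert(store: dict, enrollments: list) -> None:
    """Hypothetical helper: a repeated ID overwrites the stored record."""
    for enrollment in enrollments:
        store[enrollment["id"]] = enrollment


path = changes_path(datetime(2026, 10, 8, 18, 4, 10, tzinfo=timezone.utc))

store = {}
upsert(store, [{"id": "acen_a", "status": {"type": "in_progress"}}])
upsert(store, [{"id": "acen_a", "status": {"type": "completed"}}])
print(len(store), store["acen_a"]["status"]["type"])  # 1 completed
```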

## Listed enrollments

The Admin API lists current members’ enrollments that count toward your organization. Whichever of these events happened first determines where an enrollment counts:

* **The member enrolled in the course on Claude Academy:** It counts toward the organization or personal account that they were signed in to then.
* **The member [brought the course over from Skilljar](https://academy.claude.com/help/faq#skilljar-progress):** It counts toward the organization or personal account that they were signed in to when they first brought courses over. If any of those courses counts toward your organization, courses that arrive from Skilljar later can too.

An enrollment that a member [moves from a personal account to your organization](https://academy.claude.com/help/faq#move-course-to-organization) counts toward your organization. An enrollment is deleted when the member deletes their Claude Academy data or their Claude account.
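If you keep a local copy, an enrollment can drop out of the list when it’s deleted or when its member leaves your organization. Assuming that such an enrollment is omitted from responses rather than flagged, one way to find it is to compare your copy with a full, unfiltered listing. This is a sketch under that assumption; `prune_unlisted` and the IDs are hypothetical.

```python
def prune_unlisted(store: dict, full_listing: list) -> set:
    """Hypothetical helper: remove stored enrollments that are no longer listed.

    Assumption: full_listing has every page and no updated_at filter, and
    the API omits deleted enrollments instead of flagging them.
    """
    listed_ids = {enrollment["id"] for enrollment in full_listing}
    stale_ids = set(store) - listed_ids
    for enrollment_id in stale_ids:
        del store[enrollment_id]
    return stale_ids


# Made-up local copy and listing.
store = {"acen_a": {"id": "acen_a"}, "acen_b": {"id": "acen_b"}}
removed = prune_unlisted(store, [{"id": "acen_a"}])
print(removed, list(store))  # {'acen_b'} ['acen_a']
```

Passing a partial or filtered listing to a function like this would remove enrollments that still exist, so run it only after every page loads.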

## Errors

Errors follow the format in [Claude API errors](https://platform.claude.com/docs/en/api/errors). These errors have solutions that are specific to enrollments:

| Error | Cause | Solution |
| ----- | ----- | ----- |
| 400 `this endpoint is not supported for this organization type` | The key’s organization isn’t a Claude Enterprise organization. | Use a key from a Claude Enterprise organization. |
| 401 | The key isn’t an Enterprise Admin API key, it was disabled or deleted, or only part of it was sent. | Send a complete, active Enterprise Admin API key. A Console Admin API key or a Developer API key doesn’t work. |
| 403 `Missing required scopes. Got: {scopes} Needed: {scopes}` | The key lacks the `read:academy` scope. | [Create a key](https://platform.claude.com/docs/en/manage-claude/academy-enrollments#before-you-begin) with that scope. |
| 404 | The key is for a [parent organization](https://platform.claude.com/docs/en/manage-claude/enterprise-admin-api-key-scopes#which-organizations-a-key-reaches). | Use a key created in claude.ai in the organization whose enrollments you want. |
| 404 | Your organization has HIPAA readiness enabled. | None. The endpoint isn’t available to your organization. |
| 429 | Your organization sent too many requests. This endpoint has its own limit in addition to the [Admin API’s rate limit](https://platform.claude.com/docs/en/manage-claude/user-management#rate-limits). | Wait the number of seconds in the `retry-after` header and try again. Send one request at a time. |

The two 404 errors are identical, so the response doesn’t tell you which cause applies. Check both.
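Of the errors in the table, only a 429 is solved by trying again. This is a minimal sketch that waits on a 429 and fails immediately on any other error. `send` is a hypothetical stand-in for your request that returns the status code, headers with lowercase names, and body. The five-attempt cap and the one-second fallback are assumptions, not documented values.

```python
import time
from typing import Callable


class EnrollmentsError(Exception):
    """Hypothetical error for a request that failed."""


def get_with_retry(
    send: Callable[[], tuple],
    sleep: Callable[[float], None] = time.sleep,
    max_attempts: int = 5,  # Assumption: an arbitrary cap.
) -> dict:
    """Hypothetical helper: retry on 429 and raise on any other error."""
    for attempt in range(1, max_attempts + 1):
        status, headers, body = send()
        if status == 200:
            return body
        if status == 404:
            # The two 404 errors are identical, so report both causes.
            raise EnrollmentsError(
                "404: the key is for a parent organization, "
                "or HIPAA readiness is enabled"
            )
        if status != 429 or attempt == max_attempts:
            raise EnrollmentsError(f"{status}: {body}")
        # Assumption: wait 1 second if the header is missing.
        sleep(float(headers.get("retry-after", 1)))
    raise ValueError("max_attempts must be at least 1")


# Made-up responses: one 429, then a success.
responses = iter([
    (429, {"retry-after": "2"}, {}),
    (200, {}, {"next_page": None}),
])
waits = []  # Records each wait instead of sleeping.
body = get_with_retry(lambda: next(responses), sleep=waits.append)
print(waits, body)  # [2.0] {'next_page': None}
```

Each call finishes before the next one starts, which matches the advice to send one request at a time.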